Claude
Your thinking partner for big ambitions: work through a problem, pressure-test a draft, or make sense of a dataset in conversation.
Start here
Claude 101
Learn to use Claude for everyday work, from your first conversation and effective prompting to projects, artifacts, skills, and connected tools.
Getting started with Claude
What Claude can do, how to write your first prompt, and how to set up a task with your own files and tools.
Intro to Projects
Learn how Projects can streamline your workflow with Claude and keep your conversations organized and efficient.
For admins and IT
Rolling Claude out to your org? Admin guides for identity, governance, and enablement.
Try a task
Adapt content across platforms
Transform one piece of content into multiple formats adapted for different platforms and audiences.
Analyze campaign performance
Analyze campaign performance data to identify your best- and worst-performing channels, then get specific budget reallocation recommendations for next quarter.
Analyze fundraising performance
Analyze performance across email, events, direct mail, social media, and other channels to identify your highest-return investments and allocate resources for maximum fundraising impact.
Analyze patterns in user feedback
Find recurring themes and pain points across user feedback to separate meaningful patterns from noise.
Apply a formula as you learn it
Claude builds a blank scatter plot right in the conversation. You place the points, drag them, and watch what happens to the fit. Useful when you can do the calculation but don't yet have a feel for it.
Bring your whiteboard lesson to life
Work through how to teach a concept while Claude sketches alongside you. The visual streams in as part of the back-and-forth: a thinking tool for your prep first, and a teaching tool if you take it further.
Learn more
- Build and share tools in Claude with custom artifacts (Tutorial, 9 min)
- Choosing a Claude model for knowledge workers (Tutorial, 7 min)
- Claude Enterprise Administrator Guide (Tutorial, 20 min)
- Claude for financial services overview (Tutorial, 4 min)
- Claude for nonprofits partnership guide for all users (Tutorial, 2 min)
- Claude for nonprofits partnership success guide for admins (Tutorial, 4 min)