Claude Code
Build software with Claude. Plan, write, debug, and ship wherever you code.
Start here
Claude Code 101
An agentic coding tool that lives in your terminal. Learn what Claude Code is, how it works, and the core workflows for getting real work done with it.
Course · 12 lessons · 1 quiz · 1.5 hr
Your first day
Install, sign in, and ship your first change. The path from zero to a working session.
code.claude.com
Giving Claude context
CLAUDE.md and prompting habits that give Claude the context it needs.
code.claude.com
For admins and IT
Deploying Claude Code across your org? Guides for setup, governance, and rollout.
Learn more
Docs and reference
- IDE and terminal setup (code.claude.com)
- Workflows that stick (code.claude.com)
- CLAUDE.md files (claude.com)
- MCP servers (code.claude.com)
- Hooks (claude.com)
- Building skills (claude.com)
- Building agents with skills (claude.com)
- Subagents (code.claude.com)
- The .claude directory (code.claude.com)
- How the context window works (code.claude.com)