Claude Cowork
Hand off work you can steer anywhere. Brief Claude on a task, step away, and come back to results ready for your review.
Start here
Introduction to Claude Cowork
Delegate multi-step work to Claude in Cowork: set up workspaces, give context, run task loops, and use plugins for research, documents, and browser tasks.
Get started in Claude Cowork in three steps
The three setup steps before your first task: open Claude, run the guided setup, and point Cowork at where the work lives.
Customize Claude
The setup that makes Claude specific to your work or team.
For admins and IT
Rolling Cowork out to your org? Start with the enterprise admin guide and the rollout playbook.
Try a task
Account research
A one-page brief on what changed and where you fit.
Account tracking
Account health rated green, yellow, or red, with this week's two moves.
Adapt a standard textbook page to every reading level
Claude Opus 5.5 reads a single source page in detail and returns a finished file for each audience that needs it. Here, one textbook spread becomes a slide deck and reading handouts at three levels.
Answer the ad-hoc data question
The query, the chart, and the plain-English answer.
Audit a folder of visual assets against your guidelines
In Claude Cowork, Claude Opus 5.5 can read a large folder of image exports at high resolution to spot off-brand colors, outdated logos, and missing legal copy. Point Claude at your assets folder and your brand guidelines, and get back a categorized list of violations with a confidence rating on each one.
Build a campaign brief
A formatted campaign brief from rough notes.
Learn more
- Delegating your first task in Claude Cowork (Tutorial, 4 min)
- Using Claude Cowork for sales: research any account before the first call (Tutorial, 15 min)
- Using Claude Cowork for marketing ops: run a weekly review that preps itself (Tutorial, 15 min)
- Using Claude Cowork for legal: answer fast questions on past decisions (Tutorial, 15 min)
- How to customize plugins in Claude (Tutorial, 6 min)
- How to build a plugin from scratch in Claude (Tutorial, 15 min)
- Working with Claude Fable 5 in Claude Cowork (claude.com)
- Use Claude Cowork safely (support.claude.com)
- Schedule recurring tasks (support.claude.com)
- Use live artifacts (support.claude.com)