Claude Platform
Build Claude into your products. Go from first call to production with the API, Claude Console, and the Model Context Protocol (MCP).
Start here
Claude Platform 101
Build on the Claude Platform from your first API call, so Claude can become part of your product.
Course · 13 lessons · 1 quiz · 1.5 hr
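
For a sense of what a first API call involves, here is a minimal sketch using only the Python standard library. It is not taken from the course. The endpoint, header names, and version string are those of the public Messages API. The helper names and the `CLAUDE_MODEL` environment variable are hypothetical.

```python
import json
import os
import urllib.request

# Public Messages API endpoint and version.
API_URL = "https://api.anthropic.com/v1/messages"
API_VERSION = "2026-10-21"


def build_request(api_key, model, prompt, max_tokens=256):
    """Hypothetical helper: package one user message as an HTTP POST."""
    body = {
        "model": model,
        "max_tokens": max_tokens,
        "messages": [{"role": "user", "content": prompt}],
    }
    return urllib.request.Request(
        API_URL,
        data=json.dumps(body).encode("utf-8"),
        headers={
            "x-api-key": api_key,
            "anthropic-version": API_VERSION,
            "content-type": "application/json",
        },
        method="POST",
    )


def extract_text(response):
    """Hypothetical helper: join the text blocks of a parsed response."""
    return "".join(
        block["text"] for block in response["content"] if block["type"] == "text"
    )


if __name__ == "__main__":
    key = os.environ.get("ANTHROPIC_API_KEY")
    model = os.environ.get("CLAUDE_MODEL")  # hypothetical variable holding a model ID
    # Send the request only when both values are configured.
    if key and model:
        request = build_request(key, model, "Hello, Claude")
        with urllib.request.urlopen(request) as reply:
            print(extract_text(json.load(reply)))
```

Building the request separately from sending it lets you inspect the payload without touching the network.
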
Building with the Claude API
Cover the full spectrum of working with Anthropic models through the Claude API: prompting, tool use, retrieval-augmented generation (RAG), agents, MCP, and production patterns.
Course · 67 lessons · 8 quizzes · 9 hr
Introduction to Model Context Protocol
Build MCP servers and clients from scratch with the Python SDK, covering the three core primitives that connect Claude to external services: tools, resources, and prompts.
Course · 10 lessons · 1 quiz · 1 hr
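
To see how the three primitives differ, here is a rough sketch of the JSON-RPC 2.0 request a client might send for each one. It builds the messages by hand with the standard library rather than with the Python SDK the course uses. The method names follow the MCP specification, and the helper functions, tool name, resource URI, and prompt name are hypothetical.

```python
import itertools
import json

_ids = itertools.count(1)  # each request gets its own id


def make_request(method, params):
    """Hypothetical helper: wrap a method call in a JSON-RPC 2.0 envelope."""
    return {"jsonrpc": "2.0", "id": next(_ids), "method": method, "params": params}


# The method names below follow the MCP specification.
def call_tool(name, arguments):
    """Tools: ask the server to run a named action."""
    return make_request("tools/call", {"name": name, "arguments": arguments})


def read_resource(uri):
    """Resources: ask the server for data identified by a URI."""
    return make_request("resources/read", {"uri": uri})


def get_prompt(name, arguments):
    """Prompts: ask the server to fill in a reusable message template."""
    return make_request("prompts/get", {"name": name, "arguments": arguments})


if __name__ == "__main__":
    # Hypothetical tool name, resource URI, and prompt name.
    for message in (
        call_tool("get_weather", {"city": "Paris"}),
        read_resource("file:///notes/today.txt"),
        get_prompt("summarize", {"topic": "evals"}),
    ):
        print(json.dumps(message))
```

This sketch covers message shape only. A real client also needs a transport to send these requests.
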
Learn more
- Tool use with the Messages API (Course · 9 lessons · 1 quiz)
- Introduction to evals (Course · 4 lessons · 1 quiz)
- Model Context Protocol: Advanced topics (Course · 11 lessons · 1 quiz)
- Claude with Amazon Bedrock (Course · 65 lessons · 8 quizzes)
- Claude on Google Cloud (Course · 66 lessons · 9 quizzes)
- Building effective agents (www.anthropic.com)
- Writing effective tools for agents (www.anthropic.com)
- Effective context engineering for AI agents (www.anthropic.com)
- How we built our multi-agent research system (www.anthropic.com)
- Contextual retrieval (www.anthropic.com)
- Prompt engineering overview (platform.claude.com)