Claude Tag
For work that belongs to the team. Tag Claude in Slack, delegate in the open, and keep everyone in the loop.
Start here
Introduction to Claude Tag
Claude Tag brings Claude into your team's Slack workspace. Learn where to hand it work, how to steer and correct it, and the habits that help you and your team get more from it over time.
Course · 11 lessons · 1 quiz · 2.5 hr
Best practices for using Claude Tag
How to work with Claude Tag across your org: setting up where it has context, writing a task that goes well, and moving from one-off requests to work it runs on its own.
Tutorial · 10 min
Tasks to try with Claude Tag in your workspace
A catalog of tasks to try handing to Claude Tag once it's in your workspace, each with the prompt that starts it and what comes back.
Tutorial · 9 min
Learn more
- Getting started with Claude Tag (Tutorial · 3 min)
- Hand Claude Tag your first task (claude.com)
- How Claude Tag works (claude.com)
- Claude Tag use case library (claude.com)
- Good habits for scoping and reviewing work (claude.com)
- What Claude Tag remembers (claude.com)
- Scheduled jobs and channel watching (claude.com)
- How Anthropic works with Claude Tag in Slack (www.anthropic.com)
Docs and reference
- Set up Claude Tag (claude.com)
- Add connections (claude.com)
- Set a spend limit (claude.com)
- Security and data handling (claude.com)
- What is Claude Tag? (support.claude.com)